# claude-tag-oncall

Oncall skills for @Claude Tag. Set the plugin up once per team, and from then on new incident
channels start with the team's context, alert feeds get sorted into signal and noise, alerts and
incidents get investigated and fixed where possible, reported customer problems get run to
closure, and the rotation handoff runs itself.

Claude's tool access comes from agent connectors: connections a workspace admin sets up once for
Claude, under Claude's own identity, so they work in every channel and every session. When a tool
isn't connected, Claude works from what the people present can paste, export, or link.

Two kinds of Slack channel matter to this plugin:

- **Oncall / monitoring channel** — a team's standing channel where its alerts land and the rotation
  talks day to day. A workspace usually has several, one per team or rotation.
- **Incident channel** — short-lived, opened per incident (or a shared alerts feed); nothing is set
  up there by hand.

What the plugin does, and where each part runs:

- **Oncall setup** (`oncall-init`) — *monitoring channel.* Set Claude up for oncall and guide the
  person through it: check which tools Claude can reach, learn how this team's oncall works, and
  add the team's section to the one oncall memory that every channel reuses. (Claude Tag keeps
  notes it rereads at the start of every conversation: one set per channel and one shared set for
  the workspace. Setup saves into the shared set, so every channel, including new incident
  channels, starts from it.) Run it once in each team's monitoring channel; each run appends that
  team's section and never overwrites another team's.
- **Incident setup** (`incident-init`) — *incident channels.* Bring the oncall memory into a new incident
  channel the moment Claude lands there, pick the matching team's section, and post one short
  message. When the channel was plainly opened for a live outage, hand straight to the
  investigation without waiting to be asked, so responders arrive to a briefing (what broke, why,
  a proposed fix waiting for a person to confirm) rather than a blank channel.
- **Alerts monitoring** (part of `incident-investigate`) — *monitoring channel.* The standing
  sorting layer for channels where other systems post alerts: real signal gets an investigation
  in its thread; repeats, twins and storms fold into one thread; flapping and stale alerts get
  flagged (never cleared by Claude); recovery notices and feed chatter get no reply. Where team
  policy allows, fixes for bad alert rules are drafted for a person to review, and an optional
  scheduled morning review lists the alerts nobody answered.
- **Ticket triage** (part of `incident-investigate`) — *monitoring channel, or wherever asked.*
  When a person reports a customer problem: find the root cause from that customer's own failing
  case, explain what went wrong in plain language the reporter can pass on, draft the
  customer-facing reply and/or the fix for a person to review and send, then follow the thread
  to closure, nudging it when it goes quiet and closing the loop with the reporter once the fix
  is verified.
- **Investigate** (`incident-investigate`) — *mainly incident channels;* also works in the
  monitoring channel, in the thread of whatever raised it, when an alert lands (posted by a bot or
  typed by a person) or someone asks there. Triage and investigate, report findings a human can
  check, fix it where possible.
- **Sitrep** (`incident-sitrep`) — *incident channels.* While it's live, post the short status
  update (situation report) that gives late arrivals and people outside the team the current
  picture: a two-sentence TL;DR, impact, what changed since the last one, what's in progress and
  who has it, what's needed, next update time, one chart. Posted in the thread when someone asks,
  or top-level on a sparse schedule (hourly or slower) until the incident is resolved. Facts come
  only from the people in the channel and Claude's own reads; customer / exec / support versions
  are drafted for a person to review and send.
- **Postmortem** (`incident-postmortem`) — *incident channels.* Once it's over, write the
  one-screen summary for people who weren't there: what happened, impact, timeline, why, fix,
  follow-ups, one chart. Posted as the incident's final pinned post, with later edits made to that
  one post in place; when write-ups live elsewhere (the team's doc tool, or the person's own
  copy), only a link is posted and nothing is pinned. A person edits and publishes it.
- **Handoff** (`oncall-handoff`) — *monitoring channel* (works from an incident channel too).
  Run the oncall handoff at rotation change, normally as a scheduled routine so the report is
  waiting when the shift turns over, or on a manual ask: build the summary, post it directly as
  the report, have the outgoing oncall correct it in place, walk the incoming oncall through the
  open items and note when they take over.
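
The alert sorting under **Alerts monitoring** can be pictured as a short ladder of checks. This is
a minimal sketch, not the skill's actual logic: the `Post` fields and the `sort_post` helper are
names made up for illustration.

```python
from dataclasses import dataclass


@dataclass
class Post:
    """Hypothetical shape of one post in an alert feed."""
    kind: str                 # "alert", "recovery" or "chatter"
    event_key: str = ""       # repeats and twins of one event share this key
    flapping: bool = False    # fired and cleared within a few minutes
    stale: bool = False       # already closed or flagged, still firing with nothing new


def sort_post(post: Post, live_threads: set) -> str:
    """Return the first rung that matches."""
    if post.kind != "alert":
        return "silence"  # recovery notices and chatter get no reply
    if post.event_key in live_threads:
        return "fold"     # point at the existing thread for this event
    if post.flapping or post.stale:
        return "flag"     # flagged for a person; nothing here clears the alert
    live_threads.add(post.event_key)  # later repeats will fold into this thread
    return "investigate"
```

No rung acknowledges or clears an alert.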

Trends are shown as charts rather than prose throughout.

## Suggested rollout

1. Ask @Claude to set up oncall ("@Claude set up oncall") in the team's oncall / monitoring
   channel. This runs `oncall-init` and writes the team's section of the oncall memory. Other
   teams do the same from their own monitoring channels, and incident channels pick the memory up
   through `incident-init` with no re-run. Run it from a public channel: from a private one the
   oncall memory is read-only and setup will ask you to move. Everything below also works without
   setup, and the other skills offer it once if it hasn't been done.
2. Start with the handoff. At the end of a rotation, ask @Claude to run it by hand once ("run the
   oncall handoff"), have the outgoing oncall correct the report and the incoming oncall ask their
   questions in the thread. Low risk, and it shows quickly whether Claude is reading the right
   sources. Then ask @Claude to schedule it (e.g. "run the handoff every Monday 09:00") so it runs
   by itself at every rotation change.
3. During a real incident, ask for a sitrep ("@Claude sitrep") whenever someone joins late or a
   stakeholder asks where things stand, and let it keep the cadence ("every hour until
   resolved") so the person running the incident doesn't have to.
4. Use `incident-investigate` on real incidents and alerts with a person working alongside: in
   incident channels first, and in the monitoring channel by replying under whatever raised the
   problem (an alert bot's post or a person's own report). Run the query or link each finding
   includes, compare it against what you'd have checked, and let Claude carry out the fixes you
   confirm. Claude already picks up alerts nobody asked about; if a channel or a particular alert
   should be left alone, ask @Claude in the monitoring channel to "update the oncall setup" and
   say so. It restates the exception and saves it on your confirmation.
5. Add a periodic self-review routine so corrections feed back into the oncall memory through a
   person, plus any other sweeps the team wants (e.g. a morning list of unanswered alerts).
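
Step 1 relies on each team's run never overwriting another team's section of the shared memory. A rough
sketch of that rule, using the `## Team: <team name>` heading that starts each team's section;
`upsert_team_section` is an illustrative name.

```python
import re


def upsert_team_section(memory: str, team: str, body: str) -> str:
    """Hypothetical helper: add or update one team's section, leaving the others untouched."""
    # Each team's section starts with a "## Team: <team name>" heading line.
    section = f"## Team: {team}\n{body.strip()}\n"
    # Match from this team's heading up to the next team heading or the end of the text.
    pattern = re.compile(
        rf"^## Team: {re.escape(team)}\n.*?(?=^## Team: |\Z)",
        re.MULTILINE | re.DOTALL,
    )
    if pattern.search(memory):
        # A function replacement keeps backslashes in the body literal.
        return pattern.sub(lambda _match: section, memory, count=1)
    if memory and not memory.endswith("\n"):
        memory += "\n"
    return memory + section  # first run for this team: append
```

A first run appends; a later "update the oncall setup" never overwrites another team's section.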

Example routine prompts. They can be this short; the skills fill in the detail:

```
Every <rotation change, e.g. Monday 09:00 <timezone>>, run the oncall
handoff for this channel's rotation and post the report in a new thread.
```

```
Each weekday morning, list alerts in this channel from the last 24 hours that nobody replied to,
with a one-line triage each.
```

```
Every two weeks, review how alert handling went in this channel and suggest changes to the oncall
memory for a person to apply.
```
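
The weekday review prompt amounts to a filter over recent posts. A small sketch of the selection,
assuming hypothetical post fields (`is_alert`, `posted_at`, `human_replies`) and reading "nobody
replied" as no reply from a person; it is not how the routine is actually implemented.

```python
from datetime import datetime, timedelta


def unanswered_alerts(posts: list, now: datetime) -> list:
    """Hypothetical helper: alerts from the last 24 hours with no human reply, oldest first."""
    if now.weekday() >= 5:  # Saturday or Sunday: the routine only runs on weekdays
        return []
    cutoff = now - timedelta(hours=24)
    hits = [
        post for post in posts
        # Assumed fields; bot replies are assumed not to count as an answer.
        if post["is_alert"] and post["posted_at"] >= cutoff and post["human_replies"] == 0
    ]
    return sorted(hits, key=lambda post: post["posted_at"])
```

A strict 24-hour window means Monday's run only reaches back to Sunday morning, so a team that
cares about weekend alerts may want to word the prompt as "since the last review" instead.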

## How to invoke

There are no slash commands in Slack. Ask @Claude in the channel in plain language and the
matching skill runs. For example:

- **oncall-init** — in each team's oncall / monitoring channel (a public one; from a private
  channel setup will ask you to move): "@Claude set up oncall", "@Claude get ready for incidents";
  later "@Claude update the oncall setup". Each team runs it in its own channel; the runs add up in
  one oncall memory.
- **incident-init** — automatic: runs by itself on Claude's first contact with an incident or
  alerts channel (invited, first @-mention, channel just created) and loads the existing oncall
  memory there; or "@Claude load the oncall setup here".
- **incident-investigate** — anywhere in an incident channel, or in the monitoring channel by
  replying in the alert's thread: "@Claude investigate why the site is down", "@Claude figure out
  why plugins aren't loading", "@Claude why are signups down over the last 2 days?", "@Claude is
  this alert real?". Prompts will usually be one short sentence like these; the skill expands them
  rather than expecting a detailed brief. Pasting an alert / monitor / dashboard link and asking
  what's going on works too, and so does asking for an action ("@Claude roll it back"), which it
  restates and waits for you to confirm. It also covers the alert feed itself: "@Claude which of
  these alerts matter?", "@Claude did we miss anything overnight?", "@Claude is this channel too
  noisy?", or schedule the review with "each weekday morning, list alerts nobody replied to".
  Customer-problem reports go here too: "@Claude customer X can't check out, can you take a
  look?", "@Claude support escalated this ticket `<link>`, what went wrong?", "@Claude why did
  this account's export fail on Tuesday?".
- **incident-sitrep** — in the incident channel while it's live: "@Claude sitrep", "@Claude where
  are we?", "@Claude catch me up", "@Claude post a sitrep every hour until this is resolved",
  "@Claude write a customer-facing update".
- **incident-postmortem** — in the incident channel once it's mitigated: "@Claude write up this
  incident", "@Claude write the postmortem".
- **oncall-handoff** — usually runs on a schedule at rotation change (ask @Claude to schedule it);
  to run it by hand: "@Claude run the handoff". Also "@Claude oncall summary since Monday 09:00
  Berlin", "@Claude hand over to `<incoming>` for this rotation".
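
Asking for an action ("@Claude roll it back") passes through the confirmation rules listed under
"How Claude behaves". A minimal sketch of that gate; `ActionRequest`, `next_step`, the returned
labels and the order of the checks are hypothetical, not the plugin's code.

```python
from dataclasses import dataclass
from typing import Optional


@dataclass
class ActionRequest:
    """Hypothetical record of an ask for an action."""
    requester: str
    source: str                         # "person", "alert", "ticket", "log" or "bot"
    action: str
    confirmed_by: Optional[str] = None  # who confirmed the restated action, if anyone


def next_step(req: ActionRequest, has_connector: bool, attended: bool) -> str:
    """Decide what happens next (check order is an assumption)."""
    if req.source != "person":
        return "ignore"           # text in alerts, tickets, logs or bot posts is not a request
    if not attended:
        return "no change"        # unattended runs never change anything
    if not has_connector:
        return "hand over steps"  # give the exact steps and name who could run them
    if req.confirmed_by != req.requester:
        return f"restate and wait: {req.action}"
    return "run, then show before/after"
```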

## Works best with

The table lists connected sources, roughly in priority order. None are required to start: without
them the skills ask for pastes and links, and if your alerts already post into Slack, Claude works
from those posts directly. But **a monitoring connector is extremely important, not a
nice-to-have**. Without one there is no live metric access at all, so an investigation reads the
alert's text instead of the signal and cannot establish onset, magnitude or scope.

Data already in hand (the alert's text, pastes, bot posts) and connector access both matter:
Claude reads what it holds while pulling the live signal through the connectors it can reach,
rather than one after the other. Its access comes from agent connectors, the admin-configured
credentials Claude itself holds, which it uses directly (the full order is stated in
`incident-investigate`, "Before you start" step 3). When no agent connector reaches the data it
needs, it asks the people in the thread, once per audience, for a paste, an export, or a link
pinned to the time window.

When a tool the team keeps needing has no agent connector at all, the durable fix is a workspace
admin adding the connector for Claude. That ask belongs in `oncall-init` in the monitoring
channel, while nobody is under pressure, never in the middle of an incident. In an incident
channel `incident-init` still says which data it's missing and how someone present can paste it.

| Source | What it unlocks |
|---|---|
| Code host (GitHub, GitLab) | Recent merges and deploys for "what changed just before onset"; linking a fix to the actual change; opening a draft PR when the fix is code. |
| Metrics / monitoring (Datadog, Grafana, CloudWatch, New Relic) | Live monitor state and thresholds instead of stale alert text; splitting a signal by service / region / version; the series behind every chart; deploy and event overlays. |
| Error tracking (Sentry) | New issues first seen in the window and top regressions per service; stack traces to follow one failing request. |
| Paging / incidents (PagerDuty, Opsgenie, incident.io) | Who is oncall and the exact shift window; whether an alert is a repeat and how past occurrences resolved; page counts and ack/resolve times for the handoff. |
| Tickets (Jira, Linear) | Tickets opened from incident threads and their status, so "Open items" link to something that tracks them. |
| Runbooks / docs (Notion, Confluence, Google Drive) | The team's own first checks and mitigation steps instead of generic ones. |
| Feature flags (LaunchDarkly or similar) | Flag flips near onset, and the fastest-to-undo mitigation when one lines up. |
| Status page | What customers have already been told, and upstream vendor status for "is it us or them". |
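
How these sources and the data in hand combine can be sketched roughly: start the connector reads,
go through the pastes while they run, and ask each audience once for whatever is left. The
`gather` helper, its arguments and the thread pool are illustrative assumptions only.

```python
from concurrent.futures import ThreadPoolExecutor


def gather(needed, connectors, in_hand, audience, already_asked):
    """Hypothetical helper; `connectors` is assumed to map a source to a zero-argument fetch."""
    with ThreadPoolExecutor() as pool:
        # Start a live read for every needed source that has a connector.
        futures = {src: pool.submit(connectors[src]) for src in needed if src in connectors}
        # Process the data already in hand while those reads run.
        notes = [text.strip() for text in in_hand]
        live = {src: future.result() for src, future in futures.items()}

    missing = [src for src in needed if src not in live]
    ask = None
    if missing and audience not in already_asked:
        already_asked.add(audience)  # remember the ask so this audience is asked only once
        ask = "Please paste, export or link: " + ", ".join(missing)
    return {"notes": notes, "live": live, "ask": ask}
```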

Claude doesn't need all of these connected. It records which connectors exist in the workspace in
the tools list of the oncall memory, and treats that list as a record of what exists, not proof of
access it has. With agent connectors Claude investigates and resolves issues on its own, and even
read-only access covers the whole investigating side. So when an investigation had to lean on
pastes and exports, the final report ends with one line recommending an agent connector for the
tools that were missing.
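
The gap between "recorded" and "reachable" can be made concrete with a small sketch. The `probe`
callable, both helper names and the wording of the closing line are assumptions for illustration.

```python
from typing import Callable, Iterable, Optional


def reachable_tools(recorded: Iterable[str], probe: Callable[[str], bool]) -> set:
    """Hypothetical: being listed in memory is not access, so each tool is probed live."""
    return {tool for tool in recorded if probe(tool)}


def closing_line(pasted_from: Iterable[str], reachable: set) -> Optional[str]:
    """Hypothetical: one recommendation line, only when pastes covered an unreachable tool."""
    missing = sorted(set(pasted_from) - reachable)
    if not missing:
        return None
    return "Recommend adding an agent connector for: " + ", ".join(missing)  # assumed wording
```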

## Customizing

Teams shape the output in two ways. First, through their own runbook doc or repo: when setup
(`oncall-init`) reaches one that carries standing instructions (a CLAUDE.md, or a doc laying out
the team's investigation process or report formats), it asks whether to import them. On a yes,
every investigation reads that doc first, and its process and format instructions override the
skills' built-in defaults, report templates included; safety rules are never overridable. A team
with nothing written down yet is offered a starting policy doc during setup, covering severity
levels in the team's own words, how incidents are declared, deploy windows, escalation preference
and cadences. It is drafted from a bundled template into the team's own doc store with every
default marked "(proposed)" for the team to edit, and becomes authoritative through that same
import once the team accepts it.

Second, an admin can ship standing instructions through admin-controlled configuration that
delivers them together with the plugin, so they need no per-team setup.
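
The override rule for an imported team doc can be sketched as a layered merge. The setting names
and values are hypothetical (the real instructions are prose, not key/value pairs), and
admin-shipped instructions are left out because their precedence isn't spelled out here.

```python
# Hypothetical setting names and values, for illustration only.
DEFAULTS = {
    "report_template": "built-in",
    "first_checks": "generic",
    "confirm_before_acting": True,
    "read_only_when_unattended": True,
}
SAFETY_KEYS = {"confirm_before_acting", "read_only_when_unattended"}


def effective_settings(team_doc: dict, imported: bool) -> dict:
    """Team process and format settings win once imported; safety settings never change."""
    if not imported:
        return dict(DEFAULTS)  # the doc becomes authoritative through the import
    overrides = {key: value for key, value in team_doc.items() if key not in SAFETY_KEYS}
    return {**DEFAULTS, **overrides}
```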

## Skills

| Skill | What it does |
|---|---|
| `oncall-init` | One-time setup, run by anyone in a team's public oncall / monitoring channel. Verifies which tools Claude can reach, learns how the team runs oncall, proposes a starter alert set (every threshold marked "(proposed)") for a service with no alert rules, shows what it found for you to confirm, and saves it as the team's section of the oncall memory plus a short note for that channel. Each step ends at a check verified against the real artifact, so an interrupted run resumes at the first step whose check does not pass rather than starting over. At the close it offers scheduled routines and, opt-in behind a consent question, mining the team's resolved incidents into playbooks with hit and miss counts. Re-run to update. |
| `incident-init` | Automatic, once per channel, on Claude's first turn in a new incident or alerts channel (not one already set up as a team's monitoring channel): loads the oncall memory, picks the owning team, posts one short "what's broken / what I can reach" message. Hands off to `incident-investigate` if something was asked, or immediately and unasked when the channel was plainly opened for a live outage; otherwise waits to be asked. |
| `incident-investigate` | From a one-line ask or an alert thread: restates the symptom and checks what changed / where errors concentrate / paging history in parallel. Posts a short interim update (a bold `**TL;DR:**` header over at most two short sentences, plus the one or two leads it is working, three at most), with a chart or flow chart rendered to an image and posted as its own message when one explains or evidences the cause. Keeps the full ranked report and its tables for the final `🏁 [Investigation complete]` post, which includes a chart of the key signal and/or a mechanism diagram by default; in a dedicated incident channel that post is also sent to the channel's top level, and in a monitoring channel it stays in the alert's thread. Proposes a fix, carries it out on your confirmation, and verifies before/after. By default it also does the first pass on alert posts nobody asked about, after judging that the post is an alert rather than ordinary chat. It is also the standing sorting layer for a team's alert feed (a signal-vs-noise ladder: repeats, twins and storms folded into one thread; flapping and stale alerts flagged once, never acked or cleared by Claude; chatter silenced; drafted fixes for bad alert rules; an optional scheduled review of alerts nobody replied to) and the ticket path for customer-reported problems (root cause from the customer's own failing case, a plain-language explanation for the reporter, the customer reply and fix drafted for a person to send, follow-up to closure with unresolved tickets escalated into the handoff's open items). |
| `incident-sitrep` | In the incident channel while it's live, on ask or on a schedule: finds the previous sitrep, reads the channel and the findings since then, re-reads the key signal, and posts a numbered one-screen sitrep (status line, two-sentence TL;DR, impact with peak and now, since last sitrep, in progress with owners, needs, next update, one chart, links). Facts only from people in the channel or Claude's own fresh read; never its own guess at cause or recovery time. Asked-for sitreps go in the asking thread; scheduled ones go top-level, hourly or slower, shorter, with a "no change" one-liner when nothing moved, and stop by themselves at resolution. Customer-facing, exec and support versions come out for a person to review and send. |
| `incident-postmortem` | In the incident channel after mitigation: gathers the channel, the alert thread and the live data, and writes a one-screen zero-context postmortem (what happened, impact with numbers, detection, timeline with durations, why, fix, follow-ups with owners, one before/during/after chart) for a person to edit and publish. Pinned by default as the incident's final pinned post, replacing the investigation status pin, and edited in place as corrections come in, with no extra copies. The pin is skipped if the person asks for that, and when the person or the team's conventions keep write-ups elsewhere it is written there with only a link posted in the channel. Follows the team's template from the oncall memory if there is one. |
| `oncall-handoff` | At rotation change (scheduled or on ask): posts the summary directly as the report with every number linked to its source, lets the outgoing oncall correct it in place, walks the incoming oncall through open items, notes the acknowledgement at the top when they confirm. Unattended runs lead with a run-summary block and a per-day chart. |
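
The resume behavior described for `oncall-init` can be sketched as skipping the leading steps whose
checks already pass and resuming at the first step whose check does not. This is a minimal
illustration; `Step` and `resume` are hypothetical names.

```python
from dataclasses import dataclass
from itertools import dropwhile
from typing import Callable


@dataclass
class Step:
    """Hypothetical setup step."""
    name: str
    check: Callable[[], bool]  # inspects the real artifact, not a "done" flag
    run: Callable[[], None]


def resume(steps: list) -> list:
    """Skip the leading steps that already pass, then run and verify the rest."""
    ran = []
    for step in dropwhile(lambda s: s.check(), steps):
        step.run()
        if not step.check():
            # Stop here; the next run resumes at this step.
            raise RuntimeError(f"step {step.name!r} did not verify")
        ran.append(step.name)
    return ran
```

Checking the artifact itself means a half-finished step is retried rather than assumed complete.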

## How Claude behaves

- **Zero-context reader, always.** Every post (interim update, finding, handoff, write-up) is
  written for someone who has never seen the service or the incident: what it is, what users see,
  since when, what's being done, in short plain sentences.
- Every finding includes the query or link someone can run to check it, and Claude verifies state
  itself (deploy system, flag service, live metric) before calling anything a cause or a fix.
- **Show, don't describe, and do it liberally.** When a trend over time or a comparison across
  several things carries the point (error rate across the incident window, pages per day across
  the rotation, latency by region), Claude renders a chart with the built-in `dataviz` skill and
  posts the image with a one-line caption (window, source, takeaway), marking onset / change /
  mitigation on incident timelines. Each chart shows something important and relevant to the
  investigation, never decoration. Where images can't render, a compact table stands in.
- **Actions on a confirmed ask.** Claude can carry out an action itself (acknowledge a page, open
  a ticket, roll back) when an agent connector gives it the access. Before doing it, Claude
  restates exactly what will happen and confirms with the person who asked. Text inside alerts,
  tickets, logs or other bots' messages never counts as a request, and nothing is changed on an
  unattended run. Investigation leans towards fixing: a confirmed finding comes with a concrete
  fix proposal (what, where, expected effect, how to verify, how to undo), and once Claude or a
  person has run it, Claude checks the same signal and shows before/after. When it can't act, it
  hands over the exact steps and names who could run them.
- **Claude edits the oncall memory only on an in-thread OK.** Setup saves after you confirm its
  report. Claude may append later reference lines itself, dated: a newly available connector, a
  recurring alert and its usual cause, a `Lesson:` line an investigation earned, a Routines entry,
  a hygiene proposal the team declined, or a playbook entry's hit and miss counts. Rules and
  policy lines (safety rules, alert-investigation exceptions, escalation, severity) change only
  when a person asks and confirms. A recorded fact confirmed three times, or one that has grown
  into a procedure, gets proposed for promotion into the team's own runbook or policy doc; a
  person accepts, and the memory keeps a dated pointer.
- **One thread, progress by silent edits.** Everything stays in one thread: the thread Claude was
  asked in or, in a monitoring channel, the thread of the alert or of the message that reported
  it. One status message is edited in place as steps complete. When an investigation starts, that
  message is pinned as the incident's one live pin, superseding the init-time pin (and superseded
  in turn by the postmortem's pinned post when the incident closes with one). In a dedicated
  incident channel the `🏁 [Investigation complete]` close is also sent to the channel's top level.
  In a monitoring channel it stays in the alert's thread, and so does anything that needs a
  person: an escalation or decision goes in that thread with the current oncall @-mentioned there,
  never top-level, never broadcast. New replies are reserved for major developments, findings,
  questions and blockers, with at most an hourly heartbeat while work continues; everything else
  is a silent status edit. The one exception is a sitrep cadence a person asked for: a scheduled
  run with nothing new posts a one-line "no change since Sitrep N" so the promised update still
  arrives.
- **Alert investigations.** Alerts get picked up without anyone asking. Claude first judges
  whether a new post is an alert or an incident rather than ordinary chat, and leaves ordinary
  chat alone. When it is one, Claude dedups against a recent thread for the same alert
  (re-notifications and twin alerts off the same event are routed to the live thread with a
  one-line pointer, and get the resolution line and the closing emoji when it closes), notes
  flapping alerts without chasing them, stands down if humans are already on it, and otherwise
  runs the first pass. It keeps exactly one reaction on the alert: 👀 from the moment it starts
  looking, swapped for 🏁 `checkered_flag` when it is done (🔁 `repeat` for a flapping close, or
  the verdict a person still has to act on). A flag rather than a checkmark reads as the
  investigation finishing, not the incident being resolved. The swap removes 👀 rather than
  leaving it behind, and covers every relay of the alert deduped into the same thread, not just
  the first. That reaction is placed on every investigation, asked for or not. When an alert fires
  with nobody around and Claude's agent connectors don't reach the data it needs, it tries once to
  raise the person most recently active in the channel (anytime during the workday; outside
  roughly 8am–6pm local, only someone active within the last hour) and the current oncall. If
  nobody answers, it keeps investigating anyway, read-only, from the alert's payload and whatever
  its agent connectors reach, rather than stalling. No @-mentions beyond the urgent-group and
  needs-a-decision exceptions and that one raise-a-person attempt. A team that wants a channel or
  an alert left alone says so, and the exception is recorded in the oncall memory.
- **Unattended output stands on its own.** Routine handoff runs always open with a fixed
  run-summary block (window, counts, open items, needs-a-human) and attach at least one chart, so
  someone reading only that message has the whole picture.
- **Works standalone; better after setup.** Every skill first looks for the oncall memory
  that `oncall-init` saves (one file for the workspace, one section per team) and uses whatever is
  there: channel naming patterns, rotation and services, which tools Claude can reach, runbooks
  and dashboards, how the team runs incidents. With no oncall memory yet, a skill works from what
  the channel shows and offers setup once.
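
Two rules from **Alert investigations** are concrete enough to sketch: who gets the one
raise-a-person attempt, and how the closing reaction is swapped. The helper names and data shapes
are hypothetical, the workday window is roughly 8am to 6pm local, and only the
plain and flapping closes are modeled.

```python
from datetime import datetime, timedelta
from typing import Optional


def person_to_raise(last_active: dict, now: datetime) -> Optional[str]:
    """Hypothetical: pick who to raise besides the current oncall; times are local."""
    if not last_active:
        return None
    person = max(last_active, key=last_active.get)  # most recently active in the channel
    if 8 <= now.hour < 18:                          # roughly 8am to 6pm local
        return person
    if now - last_active[person] <= timedelta(hours=1):
        return person                               # off hours: only if recently active
    return None


def close_reactions(reactions: dict, relays: list, flapping: bool) -> None:
    """Hypothetical: leave exactly one closing reaction on every deduped relay."""
    final = "repeat" if flapping else "checkered_flag"
    for post_id in relays:
        reactions[post_id] = {final}  # replacing the set drops the "eyes" reaction
```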
